# Skills

Reusable skills that we use ourselves and that are not part of the official plugin marketplace. Each skill has its own folder, which contains the skill itself (`SKILL.md` plus any supporting files) and a README based on [`_template/README.md`](../_template/README.md).
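
A minimal sketch of that layout, assuming `skills/` and `_template/` sit side by side under the same parent directory, as the relative link implies. The `new_skill` helper, the `my-skill` name, and the stand-in template text are hypothetical and are not part of this repository.

```python
import shutil
import tempfile
from pathlib import Path


def new_skill(repo_root: Path, name: str) -> Path:
    """Hypothetical helper: create skills/<name>/ with SKILL.md and README.md."""
    # Assumption: skills/ and _template/ are siblings under repo_root.
    skill_dir = repo_root / "skills" / name
    # Raises FileExistsError instead of touching an existing skill folder.
    skill_dir.mkdir(parents=True)
    # Start the skill's README as a copy of the shared template.
    shutil.copyfile(repo_root / "_template" / "README.md", skill_dir / "README.md")
    # Empty placeholder: the skill's contents still have to be written.
    (skill_dir / "SKILL.md").touch()
    return skill_dir


# Demo in a throwaway directory, with a stand-in (hypothetical) template.
with tempfile.TemporaryDirectory() as tmp:
    root = Path(tmp)
    (root / "_template").mkdir()
    (root / "_template" / "README.md").write_text("# Template\n", encoding="utf-8")
    skill = new_skill(root, "my-skill")  # "my-skill" is a hypothetical name
    created = sorted(path.name for path in skill.iterdir())
    readme_text = (skill / "README.md").read_text(encoding="utf-8")

print(created)  # ['README.md', 'SKILL.md']
```

Any supporting files would go in the same folder as `SKILL.md`.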

Official example skills and the Agent Skills spec live in [anthropics/skills](https://github.com/anthropics/skills); installable plugins live in [anthropics/claude-plugins-official](https://github.com/anthropics/claude-plugins-official). Skills here are shared as-is and may move to one of those repositories later.
